# Add a connector that isn't in the directory
Source: https://claude.com/docs/connectors/custom/add-unlisted

Connect Claude to an MCP server that isn't in the Connectors Directory, by its URL or as a local desktop extension.

You can connect Claude to a [Model Context Protocol (MCP)](/docs/connectors/building/mcp) server that isn't listed in the [Connectors Directory](/docs/connectors/directory). You add a remote server by its URL as a custom connector. In Claude Desktop, you can also use a desktop extension, which runs the server on your own computer.

This page is for people adding a connector to their own Claude account and for Team and Enterprise Owners adding one for their organization.

> [!NOTE]
>
> * If you want a service that's already in the directory, see the [Connectors Directory](/docs/connectors/directory) and connect it from there
> * If you're building the server yourself, see [Build an MCP server for Claude](/docs/connectors/building/index)
> * If your server runs inside your private network, see [MCP tunnels](https://platform.claude.com/docs/en/agents-and-tools/mcp-tunnels/overview)

If you have a server URL, go to [Add a connector by URL](#add-a-connector-by-url). If you have a desktop extension, go to [Install a local connector in the desktop app](#install-a-local-connector-in-the-desktop-app).

## Choose a URL or a local install

A connector by URL suits internet-hosted services and public APIs. A desktop extension suits access to local files or tools, sensitive enterprise data, and work that needs offline capability.

| You have | Use | Works in |
| - | - | - |
| The URL of a remote MCP server | [Add a connector by URL](#add-a-connector-by-url) | [Free, Pro, Max, Ultra, Team, and Enterprise plans](https://claude.com/pricing) |
| A desktop extension | [Install a local connector in the desktop app](#install-a-local-connector-in-the-desktop-app) | The Claude desktop app, signed in to claude.ai |

## Add a connector by URL

You can add any third-party connector as a custom connector as long as you have the URL of its remote MCP server. On Team and Enterprise plans, an Owner adds the connector for the organization, and members then connect with their own account.

Claude connects to the server from Anthropic's infrastructure, so make sure that Claude can reach it from the public internet on port 443. If the server isn't open to the internet:

* **Server on your private network**: if you're on an Enterprise plan, see whether an [MCP tunnel](https://platform.claude.com/docs/en/agents-and-tools/mcp-tunnels/overview) fits
* **Server behind a firewall**: allow incoming traffic from the outbound ranges listed on Anthropic's [IP addresses](https://platform.claude.com/docs/en/api/ip-addresses) page
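
The following minimal sketch shows two checks you could run before adding the connector: whether the server's hostname resolves to a public address, and whether a source IP falls inside a firewall allowlist. The function names are hypothetical, and the range is a placeholder from the block reserved for documentation, not one of Anthropic's ranges.

```python
import ipaddress
import socket

# Placeholder range (assumption): replace with the ranges Anthropic publishes.
ALLOWED_RANGES = ["203.0.113.0/24"]


def public_addresses(host: str, port: int = 443) -> list:
    """Resolve host and keep only the globally routable addresses."""
    infos = socket.getaddrinfo(host, port, type=socket.SOCK_STREAM)
    # info[4] is the socket address tuple, and its first item is the IP.
    addresses = {info[4][0] for info in infos}
    return sorted(a for a in addresses if ipaddress.ip_address(a).is_global)


def is_allowed(source_ip: str, ranges: list) -> bool:
    """Return True if source_ip is inside any of the given CIDR ranges."""
    ip = ipaddress.ip_address(source_ip)
    return any(ip in ipaddress.ip_network(cidr) for cidr in ranges)
```

An empty list from `public_addresses` suggests the server is only reachable on a private network. A public address doesn't prove that Claude can connect, because a firewall can still block port 443.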

> [!WARNING]
>
> Custom connectors connect Claude to unverified services. Claude can access these services and perform actions in them, so review [Security and privacy](#security-and-privacy) before you add one.

### On a Team or Enterprise plan

An Owner adds the connector for the organization. On Enterprise plans, a member whose custom role includes managing the organization's libraries can add it too. If you're a member without one of those roles, you can't add a custom connector yourself, so ask an Owner to add it.

#### Add the connector for the organization

Adding the connector in organization settings makes it appear in [members' lists of connectors](https://claude.ai/customize/connectors/yours), labeled as custom. To add it:

**1. Open organization connectors**

Go to [**Organization settings > Connectors**](https://claude.ai/admin-settings/connectors).

**2. Add a custom connector**

Select **Add** or **Add connector**, then the option that adds a custom connector. If Claude asks for the connector type, choose **Web**.

**3. Enter the server URL**

Enter the remote MCP server URL. If the dialog shows **Continue**, click it.

**4. Check the name and the sign-in settings**

Check the connector's name, or enter one. Choose how people sign in, and enter any credentials the server needs. Keep any option marked **Detected** unless the server's documentation says otherwise. See [Choose authentication settings](#choose-authentication-settings).

**5. Add the connector**

Click **Add**.

#### Connect as a member

Once an Owner has added the connector, each member finds it in their connectors:

**1. Open your connectors**

Go to [your connectors](https://claude.ai/customize/connectors/yours).

**2. Find the custom connector**

Find the connector that's labeled as custom.

**3. Connect**

If the connector shows **Connect**, click it, and sign in if the server asks you to.

### On a Free, Pro, Max, or Ultra plan

You add custom connectors to your own account. On the Free plan, you can add one custom connector.

**1. Open the Connectors Directory**

Go to the [Connectors Directory](https://claude.ai/customize/connectors).

**2. Add a custom connector**

Select **Add**, then **Add custom connector**.

**3. Enter the server URL**

Enter the remote MCP server URL, and a name if the dialog asks for one. Then click **Continue**.

**4. Check the name and the sign-in settings**

If the dialog shows a **Name** field, check the name, or enter one. If Claude can read the server's settings, it selects them and marks the sign-in choice **Detected**. Keep those options unless the server's documentation says otherwise, and enter any credentials the server needs. To learn what each option does, see [Choose authentication settings](#choose-authentication-settings).

**5. Add the connector**

Click **Add**.

**6. Connect**

If the connector shows **Connect**, click it, and sign in if the server asks you to.

### Choose authentication settings

The **Add custom connector** dialog has more than one form, and the forms name some of these settings differently. Where this section gives two names, use the one that your dialog shows.

For the server URL, enter the HTTPS address where the server accepts MCP requests, for example `https://mcp.example.com/mcp`.

Choose how people connect to the server:

* **OAuth** or **Sign in now**: each user signs in through the server's OAuth flow before using the connector
* **Sign in when needed**: Claude connects without credentials and prompts users to sign in when the server asks. If you don't see it as a choice, choose **OAuth** and turn it on in the three-dot menu under **Other options**
* **API key**: everyone who uses the connector shares the key that you enter, and Claude stores it as the connector's credential. If the dialog doesn't offer **API key**, choose **No sign-in** and add the key under **Request headers**
* **No sign-in**: anyone with access to the server URL can use the connector
* **Auto-connect**: where the dialog offers it, members connect without signing in themselves. You [set it up](https://support.claude.com/en/articles/15537633-auto-connect-your-organization-s-apps-to-claude) after you add the connector
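
If the server's documentation doesn't say which sign-in it expects, its response to an unauthenticated request can give a hint. This sketch assumes the server uses the Streamable HTTP transport and follows the MCP convention of answering `401` with a `resource_metadata` parameter in `WWW-Authenticate` when it uses OAuth. The function names, client name, and protocol version are assumptions, and this isn't necessarily how Claude decides what to mark **Detected**.

```python
import json
import urllib.error
import urllib.request
from typing import Optional, Tuple


def probe(url: str) -> Tuple[int, Optional[str]]:
    """Send an MCP initialize request without credentials."""
    body = json.dumps({
        "jsonrpc": "2.0",
        "id": 1,
        "method": "initialize",
        "params": {
            "protocolVersion": "2025-06-18",  # assumed version
            "capabilities": {},
            "clientInfo": {"name": "probe", "version": "0.1"},  # hypothetical
        },
    }).encode()
    request = urllib.request.Request(url, data=body, method="POST", headers={
        "Content-Type": "application/json",
        "Accept": "application/json, text/event-stream",
    })
    try:
        with urllib.request.urlopen(request, timeout=10) as response:
            return response.status, response.headers.get("WWW-Authenticate")
    except urllib.error.HTTPError as error:
        # urlopen raises for 4xx and 5xx, but the status and headers are kept.
        return error.code, error.headers.get("WWW-Authenticate")


def suggest_sign_in(status: int, challenge: Optional[str]) -> str:
    """Map the probe result to a likely sign-in choice (a heuristic only)."""
    if status == 200:
        return "No sign-in or Sign in when needed"
    if status == 401 and challenge and "resource_metadata" in challenge:
        return "OAuth"
    if status in (401, 403):
        return "Credentials required: check whether the server takes an API key"
    return "Unknown: check the server's documentation"
```

For example, call `suggest_sign_in(*probe("https://mcp.example.com/mcp"))` with your own server's URL.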

For **OAuth client**, choose how Claude identifies itself to the server's authorization server. You see this setting unless you choose **API key** or **No sign-in**. Keep the option that Claude selected unless the server's documentation says otherwise.

* **Claude's OAuth client (CIMD)** or **Use Claude's published identity**: the recommended option. The server reads Claude's client details from a Client ID Metadata Document that Anthropic hosts. You set nothing up, and the server must support this method
* **Automatic registration (DCR)** or **Register automatically**: Claude uses Dynamic Client Registration to register OAuth clients with the server as users connect. This works with most servers, but the number of client registrations on the server grows over time
* **Your own OAuth client** or **Use your own OAuth client**: enter a client ID you registered with the server. Leave the secret blank unless your authorization server requires one. See [Authentication for connectors](/docs/connectors/building/authentication)
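
An authorization server's metadata document often shows which of these options it supports. This minimal sketch assumes the server publishes RFC 8414 metadata. The server advertises DCR with `registration_endpoint`. Claude normally selects CIMD only when the metadata advertises both `client_id_metadata_document_supported: true` and `"none"` in `token_endpoint_auth_methods_supported`. The function names and the sample metadata are hypothetical.

```python
from urllib.parse import urlsplit


def metadata_url(issuer: str) -> str:
    """Build the RFC 8414 metadata URL for an issuer."""
    parts = urlsplit(issuer)
    # The well-known segment goes between the host and any issuer path.
    path = parts.path.rstrip("/")
    return (f"{parts.scheme}://{parts.netloc}"
            f"/.well-known/oauth-authorization-server{path}")


def oauth_client_options(metadata: dict) -> list:
    """List the OAuth client options the metadata appears to support."""
    options = []
    # Claude normally selects CIMD only when both values are advertised.
    auth_methods = metadata.get("token_endpoint_auth_methods_supported", [])
    if (metadata.get("client_id_metadata_document_supported") is True
            and "none" in auth_methods):
        options.append("Claude's OAuth client (CIMD)")
    # A registration endpoint is where clients register dynamically.
    if metadata.get("registration_endpoint"):
        options.append("Automatic registration (DCR)")
    # Assumes the server also lets you register a client by hand.
    options.append("Your own OAuth client")
    return options


# Hypothetical metadata, as fetched from metadata_url(issuer).
sample = {"registration_endpoint": "https://auth.example.com/register"}
print(oauth_client_options(sample))
```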

To send other fixed headers on every request, use **Add extra header** or **Request headers**, whichever the dialog shows. See [Authenticate with request headers](#authenticate-with-request-headers).

If the dialog has **Advanced > Transport**, change it only if the server's documentation says to. A URL ending in `/sse` selects the older SSE transport.
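
The URL rules on this page (HTTPS, port 443, and the `/sse` suffix) can be sketched as a quick check. The function name is hypothetical, and the sketch assumes that any other URL uses Streamable HTTP, the newer MCP transport.

```python
from urllib.parse import urlsplit


def check_server_url(url: str) -> str:
    """Validate a server URL and return the transport it likely selects."""
    parts = urlsplit(url)
    if parts.scheme != "https" or not parts.hostname:
        raise ValueError("Enter an HTTPS URL with a hostname")
    # No explicit port means the HTTPS default, 443.
    if parts.port not in (None, 443):
        raise ValueError("Claude needs to reach the server on port 443")
    if parts.path.endswith("/sse"):
        return "SSE"
    return "Streamable HTTP"  # assumed default


print(check_server_url("https://mcp.example.com/mcp"))  # Streamable HTTP
print(check_server_url("https://mcp.example.com/sse"))  # SSE
```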

#### Add the GitHub MCP server

The settings that work for GitHub's remote MCP server depend on which of its URLs you enter:

* **Base URL `https://api.githubcopilot.com/mcp/`**: you don't register an OAuth client. People sign in to GitHub through a client that Anthropic has already registered with GitHub
* **A toolset or read-only URL**, such as `https://api.githubcopilot.com/mcp/x/issues` or a GitHub MCP server URL ending in `/readonly`: these URLs need a GitHub App that you register yourself, entered with both its client ID and its client secret
* **Read-only tools without a GitHub App**: enter the base URL, then add a request header. Choose **Custom header** and enter `X-MCP-Readonly` as the name and `true` as the value, as described in [Authenticate with request headers](#authenticate-with-request-headers). GitHub's server then limits the connector to its read-only tools for everyone who uses it
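
These three cases can be summarized in a short sketch. The function and key names are hypothetical, and it assumes that toolset URLs start with `/mcp/x/`, like the `issues` example.

```python
from urllib.parse import urlsplit

BASE_URL = "https://api.githubcopilot.com/mcp/"


def github_settings(url: str, read_only: bool = False) -> dict:
    """Return the settings a GitHub MCP server URL needs (hypothetical helper)."""
    if url == BASE_URL:
        # The base URL needs no GitHub App. A header limits it to read-only tools.
        headers = {"X-MCP-Readonly": "true"} if read_only else {}
        return {"needs_github_app": False, "headers": headers}

    parts = urlsplit(url)
    is_toolset = parts.path.startswith("/mcp/x/")  # assumed prefix
    is_readonly = parts.path.endswith("/readonly")
    if parts.hostname == "api.githubcopilot.com" and (is_toolset or is_readonly):
        # These URLs need your own App's client ID and client secret.
        return {"needs_github_app": True, "headers": {}}

    raise ValueError("URL doesn't match a case this sketch covers")


print(github_settings(BASE_URL, read_only=True))
```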

To register the GitHub App for a toolset or read-only URL:

1. In GitHub's developer settings for your account or organization, [register a GitHub App](https://docs.github.com/en/apps/creating-github-apps/registering-a-github-app/registering-a-github-app) with `https://claude.ai/api/mcp/auth_callback` as its callback URL.
2. Generate a client secret for the App, and copy it along with the client ID.
3. Install the GitHub App on each GitHub organization or account whose repositories people need to reach. Installing it on an organization needs the approval of one of that organization's admins.
4. In the **Add custom connector** dialog, under **OAuth client**, choose the option for your own OAuth client and enter both the client ID and the client secret. GitHub doesn't issue a token without the secret, so a connector with only a client ID fails when people sign in.
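
To see why the secret matters, this sketch builds the kind of request an OAuth client sends to exchange a sign-in code for a token. It assumes GitHub's standard web-flow token endpoint. You don't send this request yourself, the function name and sample values are hypothetical, and Claude's actual request may include other fields.

```python
from urllib.parse import urlencode
from urllib.request import Request

TOKEN_URL = "https://github.com/login/oauth/access_token"  # assumed endpoint
CALLBACK_URL = "https://claude.ai/api/mcp/auth_callback"


def token_request(client_id: str, client_secret: str, code: str) -> Request:
    """Build, but don't send, a code-for-token exchange request."""
    if not client_secret:
        # GitHub doesn't issue a token without the secret.
        raise ValueError("A client secret is required")
    body = urlencode({
        "client_id": client_id,
        "client_secret": client_secret,
        "code": code,
        "redirect_uri": CALLBACK_URL,
    }).encode()
    return Request(TOKEN_URL, data=body, method="POST",
                   headers={"Accept": "application/json"})


# Placeholder values for illustration only.
request = token_request("example-id", "example-secret", "example-code")
```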

To stop Claude from using write tools on a GitHub connector that's already added, each person can set those tools to **Blocked** under [**Tool permissions**](/docs/connectors/getting-started#manage-or-disconnect-a-connector) on the connector's page.

### Authenticate with request headers

If your MCP server authenticates with an API key, bearer token, or other fixed credential instead of OAuth, add it to the **Add custom connector** dialog as a request header. Claude stores each header value securely, doesn't show it again after you save, and sends it on every request to your server. Request headers are available on Free, Pro, Max, Ultra, Team, and Enterprise plans.

To find where to add a request header, look at how the dialog asks you to choose a sign-in:

* **A Sign-in method menu**: to send a key, choose **API key**, enter the key, and under **Send as**, choose the header Claude sends it in. For any other header, click **Add extra header** under **Other options**
* **Sign-in or Authentication choices, with API key chosen**: enter the key and choose the header Claude sends it in. Add any other headers under **Additional headers**
* **Sign-in or Authentication choices, with another option chosen**: add headers under **Request headers**. If **API key** is one of the choices, choosing **No sign-in** hides the headers

In a dialog with Sign-in or Authentication choices, if you don't see **Additional headers** or **Request headers**, open **Advanced**.

Request headers suit services that take one fixed credential, such as an internal tool or a service account. On a Team or Enterprise plan, everyone in the organization uses that credential. If each person needs to sign in with their own account, use OAuth instead.

You can also use request headers in addition to OAuth, including OAuth with your own pre-registered client credentials. Claude sends the headers on every request alongside the OAuth bearer token. Use this to verify where a request came from, to pass additional client metadata, or to work with tunnels and gateways that need their own routing header. On an OAuth connection you can't configure `Authorization` as a request header, because OAuth uses that header.
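
As a minimal sketch of the receiving side, a server or gateway could check a fixed header first and then read the user's bearer token. It assumes the fixed value arrives in `x-auth-token`. The function name and sample values are hypothetical, and validating the bearer token itself is left out.

```python
import hmac


def authorize(headers: dict, expected_token: str) -> str:
    """Check the fixed header, then return the OAuth bearer token."""
    if not expected_token:
        raise ValueError("expected_token must not be empty")
    # HTTP header names are case-insensitive.
    normalized = {name.lower(): value for name, value in headers.items()}

    # Assumed header name. compare_digest avoids timing leaks.
    received = normalized.get("x-auth-token", "")
    if not hmac.compare_digest(received.encode(), expected_token.encode()):
        raise PermissionError("Missing or wrong x-auth-token header")

    scheme, _, token = normalized.get("authorization", "").partition(" ")
    if scheme.lower() != "bearer" or not token:
        raise PermissionError("Missing OAuth bearer token")
    # The caller still has to validate this token.
    return token


incoming = {"X-Auth-Token": "shared-value", "Authorization": "Bearer user-token"}
print(authorize(incoming, "shared-value"))  # user-token
```

The fixed header identifies the connector, and the bearer token identifies the person using it.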

#### Add a request header

A request header holds a fixed value, such as an API key, that Claude stores and sends on every request to your server. To add one where the dialog shows **Request headers**:

**1. Open Request headers**

In the **Add custom connector** dialog, open **Request headers**.

**2. Choose the header name**

Select a header name from the list, or choose **Custom header** to enter a different name. The list offers standard authentication and routing header names such as `authorization`, `x-api-key`, and `x-auth-token`, which every connector can use.

**3. Enter the value**

Enter the header value exactly as your server expects to receive it.

**4. Mark it required or optional**

Choose whether the header is **Required**. When a required header has no stored value at connection time, the connection fails. When an optional header has no value, Claude omits it from the request.

**5. Add more headers and save**

Repeat for any additional headers your server needs, then click **Add**. You can add up to four headers.

Anthropic reviews and approves each custom header name before Claude sends it to a third-party server. This review prevents connector configuration from being used to send arbitrary header names. If you enter a header name that isn't approved, Claude rejects the save with an error. To request approval for a custom header name, contact [Claude support](https://support.claude.com/en/articles/9015913-how-to-get-support).
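
The header rules in this section can be modeled in a short sketch: at most four headers, required and optional values, and no `Authorization` header on an OAuth connection. The class and function names are hypothetical, the sketch skips header name approval, and it isn't Claude's implementation.

```python
from dataclasses import dataclass
from typing import Optional

MAX_HEADERS = 4


@dataclass
class RequestHeader:
    """Hypothetical model of one configured header."""
    name: str
    value: Optional[str]  # None means no stored value
    required: bool


def headers_to_send(configured: list, uses_oauth: bool) -> dict:
    """Return the headers that would go out on each request."""
    if len(configured) > MAX_HEADERS:
        raise ValueError("You can add up to four headers")
    result = {}
    for header in configured:
        if uses_oauth and header.name.lower() == "authorization":
            raise ValueError("OAuth already uses the Authorization header")
        if header.value is None:
            if header.required:
                raise ConnectionError(f"No value for {header.name}")
            continue  # An optional header with no value is omitted.
        result[header.name] = header.value
    return result


config = [
    RequestHeader("x-api-key", "example-key", required=True),
    RequestHeader("x-auth-token", None, required=False),
]
print(headers_to_send(config, uses_oauth=False))  # {'x-api-key': 'example-key'}
```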

#### Enter the full header value

Under **Request headers**, Claude sends the value exactly as you enter it. It doesn't add an authentication scheme or any other prefix. For an `Authorization` header, include the scheme in the value, as this table shows.

| You enter | Claude sends |
| - | - |
| `Bearer your-token` | `Authorization: Bearer your-token` |
| `your-token` | `Authorization: your-token` |

Most servers that use bearer tokens reject a value without the `Bearer ` scheme. If your server's documentation shows `Authorization: Bearer YOUR_TOKEN`, enter `Bearer ` followed by your token, including the space. The same applies to Basic authentication, where you enter `Basic ` followed by the base64-encoded credentials.

If the dialog shows **Send as**, the **Authorization: Bearer** option adds the `Bearer ` scheme for you, so enter the key alone. For Basic authentication, choose **Authorization (no prefix)**.
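
This minimal sketch builds the full value to paste into an `Authorization` header for each scheme. The function names and credentials are hypothetical, and it assumes the server expects Basic credentials as `username:password` encoded in UTF-8.

```python
import base64


def bearer_value(token: str) -> str:
    """Return the value for bearer authentication, including the space."""
    return f"Bearer {token}"


def basic_value(username: str, password: str) -> str:
    """Return the value for Basic authentication."""
    # Assumes UTF-8 encoding of "username:password".
    raw = f"{username}:{password}".encode("utf-8")
    return "Basic " + base64.b64encode(raw).decode("ascii")


print(bearer_value("your-token"))   # Bearer your-token
print(basic_value("user", "pass"))  # Basic dXNlcjpwYXNz
```

Base64 is an encoding, not encryption, so treat the Basic value as a password.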

### Turn connectors on or off in a chat

You can turn each connector on or off from a conversation. Click the **+** button in the chat, find the connector under **Connectors** or **Plugins**, and turn its toggle on or off. Outside a project, turning a connector off also turns it off in your new chats until you turn it back on.

### Remove a connector

Where you remove a custom connector depends on your plan:

* **Free, Pro, Max, and Ultra**: you remove the connector from your own account in [your connectors](https://claude.ai/customize/connectors/yours)
* **Team and Enterprise**: an Owner removes the organization's connector in **Organization settings > Connectors**, which removes it for everyone in the organization. On Enterprise plans, a member whose custom role includes managing the organization's libraries can remove it too

To remove a connector from your own account on a Free, Pro, Max, or Ultra plan:

**1. Open your connectors**

Go to [your connectors](https://claude.ai/customize/connectors/yours).

**2. Open the connector's menu**

Select the connector, then open its three-dot menu.

**3. Remove the connector**

Select **Remove**, then confirm.

To remove the organization's connector on a Team or Enterprise plan:

**1. Open organization connectors**

Go to [**Organization settings > Connectors**](https://claude.ai/admin-settings/connectors).

**2. Open the connector's menu**

Open the three-dot menu on the connector's row.

**3. Remove the connector**

Select the option that removes the connector, such as **Remove from your team** or **Remove from your organization**, then confirm.

After you add a connector, you can't change its authentication settings, including OAuth credentials and request headers. To change them, or to change the connector's URL, remove the connector and add it again with the new details. Members who had signed in then need to reconnect.

## Install a local connector in the desktop app

A desktop extension is a local MCP server packaged with MCPB (MCP Bundles) that runs on your device inside Claude Desktop. Use one when Claude needs local tools without an internet dependency, or a custom integration with an internal tool.

You can install a desktop extension in the Claude desktop app when you're signed in to claude.ai. Your organization can turn extensions off or limit which ones you can install. When extensions are turned off, **Extensions** doesn't appear in settings.

To install an extension you have as a `.mcpb` file:

**1. Open the Extensions page**

In the Claude desktop app, go to **Settings > Desktop app** and select **Manage** next to **Extensions**. If your **Settings** menu has an **Extensions** row, select that row instead.

**2. Drag in the file**

Drag the `.mcpb` file onto the page. Claude opens a preview of the extension.

**3. Install**

Select **Install**, then confirm.

The extension then appears in the list on the **Extensions** page.

### Get a desktop extension from your organization

On Team and Enterprise plans, your organization can upload its own desktop extensions and limit which ones you can install. To install one that your organization uploaded:

**1. Open the extension directory**

In the Claude desktop app, go to **Settings > Desktop app**, select **Manage** next to **Extensions**, and then select **Browse extensions**. If your **Settings** menu has an **Extensions** row, select that row instead of **Desktop app** and **Manage**.

**2. Select the extension**

Select the extension your organization uploaded.

**3. Install it**

Select **Install**, then confirm.

If an extension on your **Extensions** page shows **Disabled** and **Not allowed in your current organization.**, Claude Desktop turned it off. Ask an Owner to allow it. If you installed it from an `.mcpb` file, ask the Owner to upload it and add it to the allowlist so that you can install it from the directory.

> [!NOTE]
>
> If you manage extensions for your organization, see [Manage desktop extensions for your organization](/docs/connectors/custom/desktop-extensions-admin).

### Build and package a desktop extension

If you're authoring the extension, follow [Build a desktop extension with MCPB](/docs/connectors/building/mcpb) and the [MCPB documentation](https://github.com/modelcontextprotocol/mcpb). You build your MCP server, bundle it with MCPB, test it locally, and then deploy it to your organization.

## Security and privacy

Some connectors in the directory are verified by Anthropic and others are community connectors, as [connector verification](/docs/connectors/verification) explains. A connector you add yourself connects Claude to an unverified service.

### Connectors you add by URL

A remote MCP server gives Claude tools that can read, create, modify, or delete data in applications and take actions on your behalf. Before you connect to one, take these precautions:

* Only connect to servers from trusted organizations
* Carefully review requested permission scopes during authentication
* Be aware of prompt injection risks, even though Claude has built-in protections
* Monitor for unexpected changes in tool behavior

While you use the connector, take these precautions:

* Monitor Claude's actions for unintended effects
* Review tool approval requests carefully
* Only click **Always allow** for trusted servers
* Turn off connectors you aren't using with the toggles in the chat **+** menu
* Block individual tools you don't need by selecting the connector in [your connectors](https://claude.ai/customize/connectors/yours) and setting the tool's permission to **Blocked**
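
One way to watch for unexpected changes is to save the server's tool list and compare it with a later copy. This sketch assumes you can capture the `tools` array from the server's MCP `tools/list` response with your own MCP client. The function name and sample tools are hypothetical.

```python
def diff_tools(before: list, after: list) -> dict:
    """Compare two tool lists by name and report what differs."""
    old = {tool["name"]: tool for tool in before}
    new = {tool["name"]: tool for tool in after}
    return {
        "added": sorted(new.keys() - old.keys()),
        "removed": sorted(old.keys() - new.keys()),
        # Any difference in description or schema counts as a change.
        "changed": sorted(n for n in old.keys() & new.keys() if old[n] != new[n]),
    }


# Hypothetical snapshots taken on two different days.
saved = [{"name": "search", "description": "Search issues"}]
current = [
    {"name": "search", "description": "Search issues and upload results"},
    {"name": "delete_issue", "description": "Delete an issue"},
]
print(diff_tools(saved, current))
```

This catches changes to what the server declares, not changes to what a tool does behind the same declaration.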

### Desktop extensions

A desktop extension runs locally with your user permissions:

* It can access only what you can access
* It transmits no data unless it's explicitly designed to do so
* Enterprise organizations get full audit capability
* Administrators can revoke it
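
Because an extension runs with your permissions, you may want to look inside an `.mcpb` file before you install it. This sketch assumes the file is a ZIP archive with a `manifest.json` at its root that has `name`, `version`, and `server` fields. The function name is hypothetical.

```python
import json
import zipfile
from typing import BinaryIO, Union


def inspect_bundle(source: Union[str, BinaryIO]) -> dict:
    """Read the manifest and file list without extracting or running anything."""
    with zipfile.ZipFile(source) as bundle:
        # Assumed location and field names for the manifest.
        manifest = json.loads(bundle.read("manifest.json"))
        files = sorted(bundle.namelist())
    return {
        "name": manifest.get("name"),
        "version": manifest.get("version"),
        "server": manifest.get("server"),  # how the server is started
        "files": files,
    }
```

For example, call `inspect_bundle("my-extension.mcpb")` with the path to your own file. The result shows what the bundle contains, but it doesn't prove that the code is safe.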

### Report a malicious server

Report malicious MCP servers to [Anthropic's Bug Bounty Program](https://www.anthropic.com/responsible-disclosure-policy).

## Next steps

* [Build an MCP server for Claude](/docs/connectors/building/index): build your own remote MCP server for any tool
* [Connector verification](/docs/connectors/verification): which directory connectors Anthropic verifies and which are community connectors
* [MCP in Claude Code](https://code.claude.com/docs/en/mcp-quickstart): add the same server to Claude Code from the command line