# Manage desktop extensions for your organization
Source: https://claude.com/docs/connectors/custom/desktop-extensions-admin

Upload desktop extensions for a Team or Enterprise organization, choose which extensions members can install, or block desktop extensions on their computers.

Desktop extensions run on your members' computers and can use files and tools there. Unless you set limits, members choose which extensions to install, so decide which ones you want to allow. On [Team and Enterprise plans](https://claude.com/pricing), you can give members the extensions your organization builds, limit members to a list of extensions, or turn extensions off. Each control has limits, so read [what happens to extensions members already have](#what-happens-to-extensions-members-already-have) before you rely on a list.

> [!NOTE]
>
> These cases are covered on other pages:
>
> * **Installing an extension on your own computer**: see [Install a local connector in the desktop app](/docs/connectors/custom/add-unlisted#install-a-local-connector-in-the-desktop-app)
> * **Building an extension**: see [Build a desktop extension with MCPB](/docs/connectors/building/mcpb)
> * **Running Claude Desktop on your own model provider**: see [MCP, plugins, skills, and hooks](/docs/third-party/claude-desktop/extensions)

## How you control desktop extensions

A desktop extension is a local [MCP](/docs/connectors/building/mcp) server, packaged as an `.mcpb` file, that a member installs in Claude Desktop. You can use these controls together:

| Control | What it does for you | Who sets it |
| - | - | - |
| [Upload](#upload-an-extension-for-your-organization) | Members can install your extension from the directory in Claude Desktop | An Owner, or on Enterprise plans a member whose custom role sets **Libraries** to **Can manage** |
| [Allowlist](#limit-which-extensions-members-can-install) | Members can install the extensions on your list | An Owner, or on Enterprise plans a member whose custom role has **Owner access**, turns it on |
| [Block all](#block-all-desktop-extensions) (Enterprise, beta) | Extensions stop working for accounts in your organization | An Owner, or a member whose custom role has **Owner access** |
| [Device keys](#set-device-keys-for-desktop-extensions) | Extensions or the directory are off on a computer, or members can't install unsigned extensions there | An IT administrator |

For example, your company builds an extension that looks up orders in an internal database, and you don't want members to install any other extension. You upload yours, add it to the allowlist, and turn on the allowlist. Members then install it from the directory.

## Upload an extension for your organization

When you upload an extension, Claude adds it to your organization's connectors. Members then install it themselves. An extension you upload is available only to your organization, and the `name` in its `manifest.json` must be unique. To upload an extension:

**1. Open organization connectors**

Go to [**Organization settings > Connectors**](https://claude.ai/admin-settings/connectors) or **Organization settings > Plugins > Connectors**.

**2. Start the upload**

If the **Allowed extensions** row has **Upload desktop extension** beside **Add desktop extensions**, select it. Otherwise, select **Add**, then **Custom**, and then **Desktop**.

**3. Choose the file**

Select the `.mcpb` or `.dxt` file. Claude shows **Extension uploaded.**
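
Because the `name` must be unique, you may want to check it before you upload. This is a minimal sketch, assuming the file is a ZIP archive with `manifest.json` at its root and that you keep your own list of names already in use. The helper functions and extension names are hypothetical.

```python
import io
import json
import zipfile


def read_manifest(bundle):
    """Return manifest.json from an extension file (a path or a file object)."""
    # Assumption: the file is a ZIP archive with manifest.json at its root.
    with zipfile.ZipFile(bundle) as archive:
        return json.loads(archive.read("manifest.json"))


def name_is_free(bundle, names_in_use):
    """Return True if the manifest's name isn't in your list of used names."""
    return read_manifest(bundle)["name"] not in names_in_use


# Build a tiny in-memory archive as a stand-in for a real file.
# "order-lookup" and "ticket-search" are hypothetical extension names.
demo = io.BytesIO()
with zipfile.ZipFile(demo, "w") as archive:
    archive.writestr(
        "manifest.json",
        json.dumps({"name": "order-lookup", "version": "1.0.0"}),
    )

print(name_is_free(demo, {"ticket-search"}))  # True
print(name_is_free(demo, {"order-lookup"}))   # False
```

To check a real file, pass its path in place of `demo`.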

While the [allowlist](#limit-which-extensions-members-can-install) is off, members can find your extension in the directory. If the allowlist is on, add your extension to it:

**1. Open the extension's details**

In [**Organization settings > Connectors**](https://claude.ai/admin-settings/connectors), open the three-dot menu on the extension's row and select **See details**.

**2. Add it to the allowlist**

Select **Add to your team**. Claude shows **Extension added to allowlist.**

Send members the steps in [Get a desktop extension from your organization](/docs/connectors/custom/add-unlisted#get-a-desktop-extension-from-your-organization).

### Update or delete your extension

In [**Organization settings > Connectors**](https://claude.ai/admin-settings/connectors), open the three-dot menu on the extension's row and choose one of these:

* **Upload new version**: choose a file whose `manifest.json` has a higher `version` and the same `name`. For members who installed the extension from the directory, Claude Desktop downloads the update and, the next time they open the app, asks whether they want it
* **Delete**: remove the extension from your organization, and then confirm. Copies that members installed stay on their computers and keep running while the allowlist is off
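
You can test the two rules for **Upload new version** before you choose a file. This is a rough sketch, assuming versions are plain dotted numbers such as `1.2.0` that compare part by part. The helper functions and the `order-lookup` name are hypothetical, and Claude may compare versions differently.

```python
def parse_version(version):
    """Turn "1.10.0" into (1, 10, 0) so that each part compares as a number."""
    # Assumption: dotted integers only, with no pre-release suffix.
    return tuple(int(part) for part in version.split("."))


def update_problems(current, new):
    """List the reasons the new manifest wouldn't count as an update."""
    problems = []
    if new["name"] != current["name"]:
        problems.append("name must stay the same")
    if parse_version(new["version"]) <= parse_version(current["version"]):
        problems.append("version must be higher")
    return problems


# Hypothetical manifest fields for the version you already uploaded.
current = {"name": "order-lookup", "version": "1.9.0"}

print(update_problems(current, {"name": "order-lookup", "version": "1.10.0"}))
# []
print(update_problems(current, {"name": "order-lookup", "version": "1.9.0"}))
# ['version must be higher']
```

The sketch compares numbers rather than text because, as text, `1.10.0` sorts before `1.9.0`.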

## Limit which extensions members can install

With the allowlist on, members can install the extensions on your list from the directory. They can't install other extensions from the directory, or any extension from an `.mcpb` file, so upload the ones your organization builds. Build your list before you turn on the allowlist, so that members keep the extensions they need.

The allowlist is off by default, unless your organization's configuration turns it on. To build your list and turn on the allowlist:

**1. Find the allowlist**

Go to [**Organization settings > Connectors**](https://claude.ai/admin-settings/connectors) and find **Allowed extensions**. It's under **Desktop extension allowlist** or, on some Enterprise plans, **Claude Desktop**.

**2. Build the list**

Select **Add desktop extensions**, select an extension, and then select **Add to your team**. Repeat for each extension you want to allow, including the ones you uploaded.

**3. Turn on the allowlist**

Turn on the **Limit the desktop extensions that your team can install on their desktop.** toggle. Claude shows **Allowlist enabled.**

On Enterprise plans, a member whose custom role sets **Libraries** to **Can manage** can change the list but not the toggle.

To undo either choice, do one of these in [**Organization settings > Connectors**](https://claude.ai/admin-settings/connectors):

* **Take an extension off your list**: open the three-dot menu on its row and select **Remove from allowlist**. For an extension you uploaded, select **See details** first
* **Let members install any extension again**: turn off the **Limit the desktop extensions that your team can install on their desktop.** toggle

### What happens to extensions members already have

With the allowlist on, Claude Desktop checks installed extensions against your list:

* **On your list, installed from the directory**: they keep working while Claude Desktop can check them with claude.ai
* **Installed from the directory and not on your list, or installed from an `.mcpb` file**: Claude Desktop turns them off. The member sees an **Extensions Disabled** dialog, and the extension shows **Disabled** and **Not allowed in your current organization.**

If you add an extension to your list later, members can use it from the directory. For extensions that members already have:

* **Installed from the directory**: if Claude Desktop turned off the extension, the extension turns back on the next time Claude Desktop checks the allowlist, and the member doesn't need to reinstall it
* **Installed from an `.mcpb` file**: the member needs to install it again from the directory
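
To estimate the effect before you turn on the allowlist, you can model these rules against an inventory of what members have. This is a simplified sketch, not how Claude Desktop is built. It assumes you collected the inventory yourself and that Claude Desktop can check the extensions with claude.ai. The class, functions, and extension names are hypothetical.

```python
from dataclasses import dataclass


@dataclass(frozen=True)
class Installed:
    """One extension on a member's computer (hypothetical inventory record)."""
    name: str
    source: str  # "directory" or "file"


def turned_off(installed, allowlist):
    """Return the names that the allowlist would turn off."""
    # Only a listed extension installed from the directory keeps working.
    return [
        ext.name
        for ext in installed
        if ext.source != "directory" or ext.name not in allowlist
    ]


def needs_reinstall_once_listed(ext):
    """Return True if adding the extension to the list isn't enough on its own."""
    # Directory installs turn back on at the next check; file installs don't.
    return ext.source != "directory"


inventory = [
    Installed("order-lookup", "directory"),
    Installed("ticket-search", "directory"),
    Installed("file-helper", "file"),
]

print(turned_off(inventory, {"order-lookup", "file-helper"}))
# ['ticket-search', 'file-helper']
```

In this example, `file-helper` turns off even though it's on the list, because the member installed it from a file.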

> [!NOTE]
>
> Don't rely on the allowlist alone to control what runs on a computer. To turn extensions off on a computer, [set a device key](#set-device-keys-for-desktop-extensions).

The allowlist doesn't stop someone from tampering with an extension's local MCP files after it's installed.

## Block all desktop extensions

On Enterprise plans, you can turn off extensions for your members, including the ones on your list. This control is in beta and needs Claude Desktop 4.29.0 or later. To block all extensions:

**1. Turn on the allowlist**

Go to [**Organization settings > Connectors**](https://claude.ai/admin-settings/connectors) and turn on the **Limit the desktop extensions that your team can install on their desktop.** toggle. Extensions that members installed from the directory and that aren't on your list, and any they installed from an `.mcpb` file, turn off the next time Claude Desktop checks the list.

**2. Block all extensions**

Select **Block all desktop extensions**. In the **Block all desktop extensions?** dialog, select **Block all**.

When Claude Desktop next gets this setting, installed extensions stop working and the extension directory is hidden.

> [!NOTE]
>
> This choice follows the account, so someone who signs in with a personal account on the same computer isn't blocked. To block extensions for every account on a computer, [set a device key](#set-device-keys-for-desktop-extensions). If you already set `isDesktopExtensionEnabled` there, that key decides whether extensions work, even when its value is `true`. The directory stays hidden unless you also set `isDesktopExtensionDirectoryEnabled` to `true`.
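
The way this setting combines with device keys can be sketched as two checks. This is a simplified model, not Claude Desktop's code. The function and parameter names are hypothetical, `None` stands for a key that isn't set, and the sketch assumes the directory reappears only when both keys are `true`.

```python
from typing import Optional


def extensions_work(org_account: bool, extension_key: Optional[bool]) -> bool:
    """Do extensions work while the organization blocks all extensions?"""
    # If isDesktopExtensionEnabled is set, it decides, even when it's true.
    if extension_key is not None:
        return extension_key
    # Otherwise the block follows the account, so personal accounts aren't blocked.
    return not org_account


def directory_visible(extension_key: Optional[bool],
                      directory_key: Optional[bool]) -> bool:
    """Does an organization account see the directory while blocked?"""
    # Assumption: both isDesktopExtensionEnabled and
    # isDesktopExtensionDirectoryEnabled must be true.
    return extension_key is True and directory_key is True


print(extensions_work(org_account=True, extension_key=None))    # False
print(extensions_work(org_account=False, extension_key=None))   # True
print(extensions_work(org_account=True, extension_key=True))    # True
print(directory_visible(extension_key=True, directory_key=None))  # False
```

The third case is the one to watch for: a computer with `isDesktopExtensionEnabled` set to `true` keeps running extensions after you block them.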

To allow extensions again, do one of these in [**Organization settings > Connectors**](https://claude.ai/admin-settings/connectors):

* **The ones on your list**: select **Allow only the extensions on the list**
* **Any extension**: turn off the **Limit the desktop extensions that your team can install on their desktop.** toggle and, in the **Allow any desktop extension?** dialog, select **Allow any extension**

## Set device keys for desktop extensions

A device key is a setting that your device management tool installs on a computer, in a configuration profile on macOS or under `HKEY_LOCAL_MACHINE` in the registry on Windows. It applies on that computer whichever account signs in. A key that turns off extensions or the directory takes priority over your organization settings. You can set these keys:

| Key | Value | What members see |
| :- | :- | :- |
| `isDesktopExtensionEnabled` | `false` | Installed extensions stop loading, and members can't install new ones |
| `isDesktopExtensionDirectoryEnabled` | `false` | Members can't install from the directory, including the extensions you uploaded, and the ones they installed from it stop getting updates. While the allowlist is off, they can install an `.mcpb` file they have |
| `isDesktopExtensionSignatureRequired` | `true` | Members can't install an unsigned extension, and see "This extension isn't signed. Ask your administrator to allow it or install a signed version." Unsigned extensions they already have keep working |
| [`developerModeEnabled`](/docs/third-party/claude-desktop/configuration#developermodeenabled) | `false` | The app's developer tools and the option to install an unpacked extension are unavailable. Unpacked extensions that are already installed keep working |

If none of these keys is set on a computer that signs in to claude.ai, your organization settings decide what members can install there, and unsigned extensions are allowed. For members to install what you upload, don't set `isDesktopExtensionEnabled` or `isDesktopExtensionDirectoryEnabled` to `false`, and sign your extension if you set `isDesktopExtensionSignatureRequired` to `true`.
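
To reason about a combination of keys before you deploy it, you can model whether a member can install an extension. This is a minimal sketch of the rules on this page, not Claude Desktop's logic. It assumes your organization doesn't block all extensions, and it leaves out unpacked extensions. The function and its parameters are hypothetical.

```python
def can_install(keys, source, signed, allowlist_on, on_list):
    """Can a member install an extension from "directory" or "file"?

    keys holds only the device keys that are set on the computer.
    Assumption: the organization doesn't block all extensions.
    """
    # Device keys that turn things off take priority over organization settings.
    if keys.get("isDesktopExtensionEnabled") is False:
        return False
    if keys.get("isDesktopExtensionSignatureRequired") is True and not signed:
        return False
    if source == "directory":
        if keys.get("isDesktopExtensionDirectoryEnabled") is False:
            return False
        # With the allowlist on, only listed extensions can be installed.
        return on_list or not allowlist_on
    # An .mcpb file can be installed only while the allowlist is off.
    return not allowlist_on


no_directory = {"isDesktopExtensionDirectoryEnabled": False}

print(can_install(no_directory, "directory", True, True, True))  # False
print(can_install(no_directory, "file", False, False, False))    # True
print(can_install({}, "directory", False, True, True))           # True
```

The second case shows why turning off the directory alone isn't enough: while the allowlist is off, members can still install a file they have.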

For a sample profile, see [Deploy the Claude Desktop policy](/docs/cowork/hipaa-setup#deploy-the-claude-desktop-policy) and copy only the extension key. For how to deliver keys with your device management tool, see [Enterprise configuration](https://support.claude.com/en/articles/12622667-enterprise-configuration).
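
If you script your macOS profiles, a small check can catch a misspelled key before you deploy it. This sketch writes only the keys and values as property list XML, with each value as a string, as in the sample profile. It isn't a complete configuration profile, so take the surrounding structure from the sample profile. The helper function is hypothetical.

```python
import plistlib

# The extension-related device keys listed on this page.
KNOWN_KEYS = {
    "isDesktopExtensionEnabled",
    "isDesktopExtensionDirectoryEnabled",
    "isDesktopExtensionSignatureRequired",
    "developerModeEnabled",
}


def keys_to_plist(keys):
    """Return the keys as property list XML, rejecting unknown names."""
    unknown = set(keys) - KNOWN_KEYS
    if unknown:
        raise ValueError(f"unknown keys: {sorted(unknown)}")
    if not all(isinstance(value, bool) for value in keys.values()):
        raise ValueError("values must be True or False")
    # Write each value as a string, like <string>false</string> in the sample profile.
    values = {key: "true" if value else "false" for key, value in keys.items()}
    return plistlib.dumps(values).decode("utf-8")


# Turn extensions off for every account on the computer.
xml = keys_to_plist({"isDesktopExtensionEnabled": False})
print(xml)
```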

### Confirm that extensions are off on a computer

After you set `isDesktopExtensionEnabled` to `false`, check a managed computer. If your organization [blocks all extensions](#block-all-desktop-extensions), you see the same message with or without the key, so [generate a diagnostic report](/docs/cowork/hipaa-setup#confirm-the-claude-desktop-policy-loaded) instead. To check:

**1. Restart Claude Desktop**

Quit Claude Desktop on that computer and open it again.

**2. Open the Extensions page**

In a browser on that computer, open the [**Extensions** page in **Settings**](https://claude.ai/desktop/settings/desktop/extensions). Claude Desktop shows "Extensions are disabled on this device".

## Next steps

* [Build a desktop extension with MCPB](/docs/connectors/building/mcpb): package a local MCP server as an `.mcpb` file
* [Manage plugins for your organization](/docs/plugins/admin): control the plugins members can install